---
title: Models overview
url: https://platform.claude.com/docs/en/models/overview
description: Claude is a family of state-of-the-art large language models developed by Anthropic. This guide introduces the available models and compares their performance.
---

# Models overview

Claude is a family of state-of-the-art large language models developed by Anthropic. Compare the current lineup, find the model ID for every platform, and open each model's page for its full specs and resources.

<HomeQuickChip icon="Signpost" href="https://platform.claude.com/docs/en/about-claude/models/choosing-a-model">
  Choosing a model
</HomeQuickChip>

<HomeQuickChip icon="DollarSign" href="https://platform.claude.com/docs/en/about-claude/pricing">
  Pricing
</HomeQuickChip>

<HomeQuickChip icon="ArrowUpCircle" href="https://platform.claude.com/docs/en/about-claude/models/migration-guide">
  Migration guide
</HomeQuickChip>

## Latest models

If you’re unsure which model to use, start with [Claude Opus 5.6](https://platform.claude.com/docs/en/models/opus-5-6/overview) for most workloads. Use [Claude Fable 5.2](https://platform.claude.com/docs/en/models/fable-5-2/overview) for demanding reasoning and long-horizon agentic work, or when your evals on Claude Opus 5.6 at higher effort still fall short. All current models support text and image input, text output, multilingual capabilities, and tool use. If your organization uses zero data retention, check the [data retention requirements](https://platform.claude.com/docs/en/manage-claude/api-and-data-retention#model-specific-data-retention-requirements) before you choose Claude Opus 5.6 or Claude Fable 5.2.

| Feature | Claude Fable 5.2 | Claude Opus 5.6 | Claude Sonnet 5.6 | Claude Haiku 5.5 |
| :---- | :---- | :---- | :---- | :---- |
| Description | For demanding reasoning and long-horizon agentic work | For long-running agentic coding and knowledge work | The best combination of speed and intelligence | For high-volume, latency-sensitive tasks such as classification, extraction, and routing |
| Model page | [Claude Fable 5.2](https://platform.claude.com/docs/en/models/fable-5-2/overview) | [Claude Opus 5.6](https://platform.claude.com/docs/en/models/opus-5-6/overview) | [Claude Sonnet 5.6](https://platform.claude.com/docs/en/models/sonnet-5-6/overview) | [Claude Haiku 5.5](https://platform.claude.com/docs/en/models/haiku-5-5/overview) |
| Comparative latency | Moderate | Moderate | Fast | Fastest |
| [Pricing](https://platform.claude.com/docs/en/about-claude/pricing) | $8 / input MTok, $40 / output MTok | $4 / input MTok, $20 / output MTok | $2 / input MTok, $10 / output MTok | From $0.10 / input MTok, from $0.50 / output MTok |
| Claude API ID | `claude-fable-5-2` | `claude-opus-5-6` | `claude-sonnet-5-6` | `claude-haiku-5-5` |
| [Thinking](https://platform.claude.com/docs/en/build-with-claude/thinking) | Adaptive (always on) | Adaptive (always on) | Adaptive (always on) | Adaptive |
| [Default effort](https://platform.claude.com/docs/en/build-with-claude/effort) | `high` | `medium` | `medium` | `medium` |
| [Context window](https://platform.claude.com/docs/en/build-with-claude/context-windows) | 1M tokens | 1M tokens | 1M tokens | 1M tokens |
| Max output | 128K tokens | 128K tokens | 128K tokens | 128K tokens |
| Reliable knowledge cutoff | Jun 2026 | Oct 2026 | Oct 2026 | Jun 2026 |
| Training data cutoff | Jun 2026 | Oct 2026 | Oct 2026 | Jun 2026 |
| [Retirement](https://platform.claude.com/docs/en/about-claude/model-deprecations) | Not sooner than November 9, 2027 | Not sooner than December 21, 2027 | Not sooner than December 21, 2027 | Not sooner than October 7, 2027 |
| Claude API alias | `claude-fable-5-2` | `claude-opus-5-6` | `claude-sonnet-5-6` | `claude-haiku-5-5` |
| [Amazon Bedrock ID](https://platform.claude.com/docs/en/build-with-claude/claude-in-amazon-bedrock) | `global.anthropic.claude-fable-5-2` | `global.anthropic.claude-opus-5-6` | `global.anthropic.claude-sonnet-5-6` | `anthropic.claude-haiku-5-5` |
| [Claude Models on Google Cloud (Google managed) ID](https://platform.claude.com/docs/en/build-with-claude/claude-models-on-google-cloud/google-managed) | `claude-fable-5-2` | `claude-opus-5-6` | `claude-sonnet-5-6` | `claude-haiku-5-5` |
| [Microsoft Foundry ID](https://platform.claude.com/docs/en/build-with-claude/claude-in-microsoft-foundry) | `claude-fable-5-2` | `claude-opus-5-6` | `claude-sonnet-5-6` | `claude-haiku-5-5` |
| [Claude Platform on AWS ID](https://platform.claude.com/docs/en/build-with-claude/claude-platform-on-aws) | `claude-fable-5-2` | `claude-opus-5-6` | `claude-sonnet-5-6` | `claude-haiku-5-5` |
| [Claude Models on Google Cloud (Anthropic managed) ID](https://platform.claude.com/docs/en/build-with-claude/claude-models-on-google-cloud/anthropic-managed) | `claude-fable-5-2` | `claude-opus-5-6` | `claude-sonnet-5-6` | `claude-haiku-5-5` |

* **Comparative latency:** Relative to the current lineup. Actual latency depends on prompt length, output length, and thinking effort.
* **Pricing:** Base price per million tokens (MTok). Batch API requests are 50% off. Prompt cache reads cost 10% of the base input price, except on Claude Fable 5.2 and Claude Fable 5.1 (2.5%) and on Claude Opus 5.6, Claude Opus 5.5, Claude Sonnet 5.6, and Claude Sonnet 5.5 (5%). See [Pricing](https://platform.claude.com/docs/en/about-claude/pricing) for cache-write, long-context, and per-platform pricing.
* **Claude API ID:** Every Claude model ID is a pinned snapshot, including the dateless IDs used from the 4.6 generation on.
* **Thinking:** Adaptive thinking lets the model decide how much to think, steered by effort. Extended thinking is the manual mode on earlier models, set with `thinking.type: "enabled"` plus `budget_tokens`; it is deprecated on Claude Opus 4.6 and Claude Sonnet 4.6 and not accepted on later models.
* **Default effort:** The default value of the `effort` parameter on the Claude API. Set `effort` explicitly to use a different level.
* **Context window:** On the current tokenizer (introduced with Claude Opus 4.7), 1M tokens is roughly 555K words or 2.5M Unicode characters. Earlier models fit about 750K words in 1M tokens, so on those models 200K tokens is roughly 150K words.
* **Max output:** The limit on the synchronous Messages API. On the Message Batches API, Claude Opus 5.5, Claude Opus 5, Claude Sonnet 5.5, Claude Sonnet 5, Claude Haiku 5.5, Claude Opus 4.8, Claude Opus 4.7, Claude Opus 4.6, and Claude Sonnet 4.6 support up to 300K output tokens with the `output-300k-2026-03-24` beta header.
* **Reliable knowledge cutoff:** The date through which the model’s knowledge is most extensive and reliable. The training data cutoff marks the end of the broader range of data used in training. See Anthropic’s [Transparency Hub](https://www.anthropic.com/transparency) for details.
* **Retirement:** Anthropic’s commitment for the platforms that Anthropic operates. Partner-operated platforms set their own dates.
* **Claude API alias:** For models before the 4.6 generation, the alias is a convenience pointer that resolves to the dated ID. Dateless IDs are their own pinned snapshot; the alias row repeats them.
* **Amazon Bedrock ID:** The ID on Bedrock’s `bedrock-mantle` endpoint. For a model that Bedrock serves only on its `bedrock-runtime` endpoint, the table shows the inference profile ID instead. Bedrock offers global endpoints (dynamic routing) and regional endpoints (guaranteed data routing) for Claude Sonnet 4.5 and later, and sets its own lifecycle dates.
* **Claude Models on Google Cloud (Google managed) ID:** This platform offers global, multi-region, and regional endpoints, and sets its own lifecycle dates.
* **Microsoft Foundry ID:** Foundry deployments default to the Claude API model ID (the alias, where one exists); the deployment name is what you send. Foundry follows the Claude API lifecycle schedule.
* **Claude Platform on AWS ID:** Claude Platform on AWS uses the Claude API model IDs (the dateless form where the Claude API has an alias), not Bedrock-style IDs, and follows Anthropic’s first-party model lifecycle.
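The word-to-token ratios in the context window note give a rough way to size a document before you send it. The following is a minimal sketch that assumes those ratios hold for your text; `estimate_tokens` and the `"current"` and `"earlier"` labels are hypothetical names, and real counts vary with language and content.

```python
import math

# Approximate words per 1M tokens, taken from the context window note.
# The dictionary keys are hypothetical labels, not API values.
WORDS_PER_MTOK = {
    "current": 555_000,  # tokenizer introduced with Claude Opus 4.7
    "earlier": 750_000,  # models before Claude Opus 4.7
}


def estimate_tokens(words: int, tokenizer: str = "current") -> int:
    """Hypothetical helper: scale a word count to a rough token count, rounding up."""
    return math.ceil(words * 1_000_000 / WORDS_PER_MTOK[tokenizer])


print(estimate_tokens(150_000, "earlier"))  # 200000
print(estimate_tokens(150_000, "current"))  # 270271
```

By these ratios, the same text uses about 35% more tokens on the current tokenizer, which matters when you compare costs across model generations.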

For more detail on the IDs and prices in this table, see [Model IDs and versioning](https://platform.claude.com/docs/en/about-claude/models/model-ids-and-versions) and [Pricing](https://platform.claude.com/docs/en/about-claude/pricing).
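The base prices, cache-read rates, and batch discount above combine into a per-request estimate. This is a minimal sketch: `estimate_cost` is a hypothetical helper, it ignores cache writes, long-context pricing, and per-platform pricing, and it assumes the 50% batch discount applies to the whole total. Claude Haiku 5.5 is omitted because the table lists only starting prices for it.

```python
# (input $/MTok, output $/MTok, cache-read fraction of the input price),
# copied from the table and the pricing note.
PRICES = {
    "claude-fable-5-2": (8.00, 40.00, 0.025),
    "claude-opus-5-6": (4.00, 20.00, 0.05),
    "claude-sonnet-5-6": (2.00, 10.00, 0.05),
}


def estimate_cost(
    model: str,
    input_tokens: int,
    output_tokens: int,
    cache_read_tokens: int = 0,
    batch: bool = False,
) -> float:
    """Hypothetical helper: estimated USD cost. input_tokens excludes cache reads."""
    input_price, output_price, cache_fraction = PRICES[model]
    total = (
        input_tokens * input_price
        + output_tokens * output_price
        + cache_read_tokens * input_price * cache_fraction
    ) / 1_000_000
    # Assumption: the batch discount halves every component of the total.
    return total * 0.5 if batch else total


# 100K uncached input, 10K output, and 400K cache reads: 0.40 + 0.20 + 0.08.
print(f"${estimate_cost('claude-opus-5-6', 100_000, 10_000, 400_000):.2f}")  # $0.68
# The same uncached input and output through the Batch API.
print(f"${estimate_cost('claude-opus-5-6', 100_000, 10_000, batch=True):.2f}")  # $0.30
```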

Once you’ve picked a model, [learn how to make your first API call](https://platform.claude.com/docs/en/get-started). To understand how model IDs, aliases, and snapshots work, see [Model IDs and versioning](https://platform.claude.com/docs/en/about-claude/models/model-ids-and-versions). For the reliable-knowledge and training-data cutoffs behind each model, see Anthropic’s [Transparency Hub](https://www.anthropic.com/transparency).
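The model ID, thinking mode, and effort level all end up as fields in a Messages API request body. The following sketch builds that body without sending it. The `{"type": "adaptive"}` value and the placement of `effort` under `output_config` are assumptions to check against the thinking and effort pages, 128K is read as 128,000 tokens, and `build_request` is a hypothetical helper.

```python
from typing import Optional

MAX_OUTPUT_TOKENS = 128_000  # assumption: the table's "128K tokens" read as 128,000


def build_request(
    model: str, prompt: str, max_tokens: int = 16_000, effort: Optional[str] = None
) -> dict:
    """Hypothetical helper: request body for a model that uses adaptive thinking."""
    if max_tokens > MAX_OUTPUT_TOKENS:
        raise ValueError("max_tokens exceeds the synchronous output limit")
    body = {
        "model": model,
        "max_tokens": max_tokens,
        "thinking": {"type": "adaptive"},  # assumed value for adaptive thinking
        "messages": [{"role": "user", "content": prompt}],
    }
    # Omitting effort leaves the model's default in place.
    if effort is not None:
        body["output_config"] = {"effort": effort}  # assumed field placement
    return body


# Claude Opus 5.6 defaults to medium effort, so request high explicitly.
request = build_request("claude-opus-5-6", "Review this design.", effort="high")
print(request["output_config"])  # {'effort': 'high'}
```

The body has no `budget_tokens` field because models after the 4.6 generation do not accept manual extended thinking.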

## All models

Older models might still be available, but where possible, you should default to the [latest models](https://platform.claude.com/docs/en/models/overview#latest-models-comparison). To move to a newer model, see [Migration guides](https://platform.claude.com/docs/en/about-claude/models/migration-guide). For retirement dates, see [Model deprecations](https://platform.claude.com/docs/en/about-claude/model-deprecations).

| Model | Context window | Max output | Base input price | Base output price |
| :---- | :---- | :---- | :---- | :---- |
| [Claude Fable 5.2](https://platform.claude.com/docs/en/models/fable-5-2/overview) | 1M tokens | 128K tokens | $8 / MTok | $40 / MTok |
| [Claude Opus 5.6](https://platform.claude.com/docs/en/models/opus-5-6/overview) | 1M tokens | 128K tokens | $4 / MTok | $20 / MTok |
| [Claude Sonnet 5.6](https://platform.claude.com/docs/en/models/sonnet-5-6/overview) | 1M tokens | 128K tokens | $2 / MTok | $10 / MTok |
| [Claude Haiku 5.5](https://platform.claude.com/docs/en/models/haiku-5-5/overview) | 1M tokens | 128K tokens | From $0.10 / MTok | From $0.50 / MTok |
| [Claude Mythos 5.2](https://platform.claude.com/docs/en/models/mythos-5-2/overview) ([limited availability](https://support.claude.com/articles/14604842)) | 1M tokens | 128K tokens | $8 / MTok | $40 / MTok |
| [Claude Fable 5.1](https://platform.claude.com/docs/en/models/fable-5-1/overview) | 1M tokens | 128K tokens | $10 / MTok | $50 / MTok |
| [Claude Mythos 5.1](https://platform.claude.com/docs/en/models/mythos-5-1/overview) ([limited availability](https://support.claude.com/articles/14604842)) | 1M tokens | 128K tokens | $10 / MTok | $50 / MTok |
| [Claude Fable 5](https://platform.claude.com/docs/en/models/fable-5/overview) | 1M tokens | 128K tokens | $10 / MTok | $50 / MTok |
| [Claude Mythos 5](https://platform.claude.com/docs/en/models/mythos-5/overview) ([limited availability](https://support.claude.com/articles/14604842)) | 1M tokens | 128K tokens | $10 / MTok | $50 / MTok |
| [Claude Opus 5.5](https://platform.claude.com/docs/en/models/opus-5-5/overview) | 1M tokens | 128K tokens | $4 / MTok | $20 / MTok |
| [Claude Opus 5](https://platform.claude.com/docs/en/models/opus-5/overview) | 1M tokens | 128K tokens | $5 / MTok | $25 / MTok |
| [Claude Opus 4.8](https://platform.claude.com/docs/en/models/opus-4-8/overview) | 1M tokens | 128K tokens | $5 / MTok | $25 / MTok |
| [Claude Opus 4.7](https://platform.claude.com/docs/en/models/opus-4-7/overview) | 1M tokens | 128K tokens | $5 / MTok | $25 / MTok |
| [Claude Opus 4.6](https://platform.claude.com/docs/en/models/opus-4-6/overview) | 1M tokens | 128K tokens | $5 / MTok | $25 / MTok |
| [Claude Opus 4.5](https://platform.claude.com/docs/en/models/opus-4-5/overview) | 200K tokens | 64K tokens | $5 / MTok | $25 / MTok |
| Claude Opus 4.1 ([retired, except on Claude Models on Google Cloud (Google managed) and Bedrock](https://platform.claude.com/docs/en/about-claude/model-deprecations)) | 200K tokens | 32K tokens | $15 / MTok | $75 / MTok |
| Claude Opus 4 ([retired, except on Claude Models on Google Cloud (Google managed)](https://platform.claude.com/docs/en/about-claude/model-deprecations)) | 200K tokens | 32K tokens | $15 / MTok | $75 / MTok |
| [Claude Sonnet 5.5](https://platform.claude.com/docs/en/models/sonnet-5-5/overview) | 1M tokens | 128K tokens | $2 / MTok | $10 / MTok |
| [Claude Sonnet 5](https://platform.claude.com/docs/en/models/sonnet-5/overview) | 1M tokens | 128K tokens | $2 / MTok | $10 / MTok |
| [Claude Sonnet 4.6](https://platform.claude.com/docs/en/models/sonnet-4-6/overview) | 1M tokens | 128K tokens | $3 / MTok | $15 / MTok |
| Claude Sonnet 4.5 ([retired, except on Amazon Bedrock (bedrock-runtime)](https://platform.claude.com/docs/en/about-claude/model-deprecations)) | 200K tokens | 64K tokens | $3 / MTok | $15 / MTok |
| Claude Sonnet 4 ([retired, except on Claude Models on Google Cloud (Google managed)](https://platform.claude.com/docs/en/about-claude/model-deprecations)) | 200K tokens | 64K tokens | $3 / MTok | $15 / MTok |
| [Claude Haiku 4.5](https://platform.claude.com/docs/en/models/haiku-4-5/overview) | 200K tokens | 64K tokens | $1 / MTok | $5 / MTok |

* **MTok:** Million tokens. $5 / MTok is $5 for every million tokens.
* **Limited availability:** Available only to organizations verified through Anthropic’s verification programs, such as the [Cyber Verification Program](https://support.claude.com/articles/14604842). To request access, apply to the program that covers your use case.
* **Retired:** A retired model might still be available on the cloud platforms named in its row. See [Model deprecations](https://platform.claude.com/docs/en/about-claude/model-deprecations) for details.
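The limits and prices in the table can narrow a shortlist: drop the models a request does not fit, then sort the rest by cost. This sketch uses five rows from the table and assumes that K and M are decimal (1,000 and 1,000,000) and that input plus output must fit in the context window. `Model` and `shortlist` are hypothetical names, and cost says nothing about output quality.

```python
from dataclasses import dataclass


@dataclass(frozen=True)
class Model:
    """Hypothetical record mirroring one row of the table."""
    name: str
    context_window: int
    max_output: int
    input_price: float   # USD per MTok
    output_price: float  # USD per MTok


MODELS = [
    Model("Claude Fable 5.2", 1_000_000, 128_000, 8, 40),
    Model("Claude Opus 5.6", 1_000_000, 128_000, 4, 20),
    Model("Claude Sonnet 5.6", 1_000_000, 128_000, 2, 10),
    Model("Claude Opus 4.5", 200_000, 64_000, 5, 25),
    Model("Claude Haiku 4.5", 200_000, 64_000, 1, 5),
]


def shortlist(input_tokens: int, output_tokens: int) -> list:
    """Return the names of models that fit the request, cheapest first."""
    fitting = [
        m for m in MODELS
        # Assumption: input and output share the context window.
        if input_tokens + output_tokens <= m.context_window
        and output_tokens <= m.max_output
    ]
    fitting.sort(
        key=lambda m: input_tokens * m.input_price + output_tokens * m.output_price
    )
    return [m.name for m in fitting]


# A 300K-token prompt rules out both 200K-window models.
print(shortlist(300_000, 8_000))
# ['Claude Sonnet 5.6', 'Claude Opus 5.6', 'Claude Fable 5.2']
```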

## Using the Models API

You can query model capabilities and token limits programmatically with the [Models API](https://platform.claude.com/docs/en/api/models/list). The response includes [`max_input_tokens`](https://platform.claude.com/docs/en/api/models#model_info.max_input_tokens), [`max_tokens`](https://platform.claude.com/docs/en/api/models#model_info.max_tokens), and a [`capabilities`](https://platform.claude.com/docs/en/api/models#model_info.capabilities) object for every available model.
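The following minimal sketch reads those token limits from a List Models response. The helper names and the sample page are hypothetical; the code calls the live API only when `ANTHROPIC_API_KEY` is set.

```python
import json
import os
import urllib.request


def fetch_models(api_key: str) -> dict:
    """Hypothetical helper: fetch the first page of models."""
    request = urllib.request.Request(
        "https://api.anthropic.com/v1/models",
        headers={"x-api-key": api_key, "anthropic-version": "2026-10-21"},
    )
    with urllib.request.urlopen(request) as response:
        return json.load(response)


def token_limits(page: dict) -> dict:
    """Map each model ID to (max_input_tokens, max_tokens)."""
    return {
        model["id"]: (model["max_input_tokens"], model["max_tokens"])
        for model in page["data"]  # models are listed under "data"
    }


# Hypothetical page, used when no API key is available.
SAMPLE_PAGE = {
    "data": [
        {"id": "model-a", "max_input_tokens": 1000, "max_tokens": 100,
         "capabilities": {}},
    ]
}

key = os.environ.get("ANTHROPIC_API_KEY")
print(token_limits(fetch_models(key) if key else SAMPLE_PAGE))
```

Reading limits at runtime avoids hard-coding values that differ between models.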

Each model in the response also has a [`line`](https://platform.claude.com/docs/en/api/models#model_info.line) field, which names the model line it belongs to. Claude Opus 4.5 and Claude Opus 4.6 both report `opus`. Use `line` to group models, for example, in a model picker. `line` is `null` when a model belongs to no line. Read `line` instead of inferring it from the model’s `id`. Anthropic might add more lines, so don’t treat the set of values as fixed.
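A model picker might group entries as in this sketch, which treats the set of lines as open-ended and handles `null`. The `group_by_line` helper, the `"other"` bucket, and the sample IDs are illustrative assumptions.

```python
from collections import defaultdict


def group_by_line(models: list) -> dict:
    """Hypothetical helper: group model IDs by their `line` field."""
    groups = defaultdict(list)
    for model in models:
        # JSON null parses to None; "other" is a label chosen for this example.
        line = model["line"] if model["line"] is not None else "other"
        groups[line].append(model["id"])
    return dict(groups)


# Illustrative entries. Both Opus models report "opus".
models = [
    {"id": "claude-opus-4-6", "line": "opus"},
    {"id": "claude-opus-4-5", "line": "opus"},
    {"id": "example-model", "line": None},
]
print(group_by_line(models))
# {'opus': ['claude-opus-4-6', 'claude-opus-4-5'], 'other': ['example-model']}
```

Because the groups come from the data, a newly added line appears without a code change.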

Each model’s `capabilities` object includes [`thinking.types.disabled`](https://platform.claude.com/docs/en/api/models#thinking_types.disabled), which reports whether the model accepts `thinking: {type: "disabled"}`, the setting that [turns thinking off](https://platform.claude.com/docs/en/build-with-claude/thinking/turn-off). Its `supported` field is `false` when the model rejects `"disabled"` with a 400 error. On a model that doesn’t support thinking at all, `supported` is `true`. Even when `supported` is `true`, the API can still reject a `"disabled"` request for another reason, such as an [effort](https://platform.claude.com/docs/en/build-with-claude/effort) level that the model doesn’t allow with thinking off.
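One way to use this flag is to check it before turning thinking off, so an unsupported setting fails locally instead of as a 400 error. This is a minimal sketch; `with_thinking_off` and both sample models are hypothetical, and the nested dictionary shape is inferred from the dotted field path.

```python
def with_thinking_off(model: dict, body: dict) -> dict:
    """Hypothetical helper: return a copy of `body` with thinking disabled."""
    # Assumption: thinking.types.disabled.supported maps to nested JSON objects.
    disabled = model["capabilities"]["thinking"]["types"]["disabled"]
    if not disabled["supported"]:
        raise ValueError(f"{model['id']} rejects thinking type 'disabled'")
    return {**body, "thinking": {"type": "disabled"}}


def sample(model_id: str, supported: bool) -> dict:
    """Build a hypothetical model entry for the example."""
    types = {"disabled": {"supported": supported}}
    return {"id": model_id, "capabilities": {"thinking": {"types": types}}}


body = with_thinking_off(sample("model-a", True), {"max_tokens": 1024})
print(body)  # {'max_tokens': 1024, 'thinking': {'type': 'disabled'}}
```

Passing the check is necessary but not sufficient, so the caller still needs to handle a 400 response.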

Each model’s `capabilities` object also includes [`thinking.types.between_tools`](https://platform.claude.com/docs/en/api/models#thinking_types.between_tools), which reports whether the model accepts `thinking: {type: "between_tools"}`, the setting that [turns off up-front thinking](https://platform.claude.com/docs/en/build-with-claude/thinking/turn-off). `supported` is `false` when the model rejects `"between_tools"` with a 400 error. Even when `supported` is `true`, the API can still reject a `"between_tools"` request for another reason, such as an [effort](https://platform.claude.com/docs/en/build-with-claude/effort) level that the model doesn’t allow with `"between_tools"`. For Claude Sonnet 5.5, for example, the Models API reports `thinking.types.between_tools.supported` as `true` and `thinking.types.disabled.supported` as `false`.
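The two flags together can drive a fallback: turn thinking off where the model allows it, and otherwise turn off only up-front thinking. In this sketch, the preference order and the `least_thinking` helper are assumptions; the Claude Sonnet 5.5 values are the ones quoted above.

```python
from typing import Optional


def least_thinking(capabilities: dict) -> Optional[dict]:
    """Hypothetical helper: pick the accepted setting with the least thinking."""
    types = capabilities["thinking"]["types"]
    # Assumed preference order: fully off first, then no up-front thinking.
    for name in ("disabled", "between_tools"):
        if types.get(name, {}).get("supported", False):
            return {"type": name}
    return None  # neither setting is accepted; omit the override


# Values reported for Claude Sonnet 5.5.
sonnet_5_5 = {
    "thinking": {
        "types": {
            "disabled": {"supported": False},
            "between_tools": {"supported": True},
        }
    }
}
print(least_thinking(sonnet_5_5))  # {'type': 'between_tools'}
```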

Each model’s `capabilities` object also includes [`server_tools`](https://platform.claude.com/docs/en/api/models#model_capabilities.server_tools), which reports whether the model accepts the [web search](https://platform.claude.com/docs/en/agents-and-tools/tool-use/web-search-tool) and [code execution](https://platform.claude.com/docs/en/agents-and-tools/tool-use/code-execution-tool) tools. It doesn’t cover other server tools, such as web fetch. `server_tools.web_search.supported` and `server_tools.code_execution.supported` are `true` when the model accepts at least one version of that tool, not necessarily every version. `server_tools.supported` is `true` when the model accepts at least one of the two tools. Even when a tool is supported, your organization’s settings can still cause a request that uses it to fail. For example, an administrator can [disable web search](https://platform.claude.com/docs/en/agents-and-tools/tool-use/web-search-tool#how-to-use-web-search).
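Because `server_tools.supported` is `true` when either tool is accepted, filtering for a specific tool means reading the per-tool flag. The following minimal sketch shows the difference; the helper names and sample models are hypothetical.

```python
def models_with_tool(models: list, tool: str) -> list:
    """Hypothetical helper: IDs of models that accept some version of `tool`."""
    return [
        model["id"]
        for model in models
        if model["capabilities"]["server_tools"][tool]["supported"]
    ]


def sample(model_id: str, web_search: bool, code_execution: bool) -> dict:
    """Build a hypothetical entry; the summary flag is the OR of the two tools."""
    server_tools = {
        "supported": web_search or code_execution,
        "web_search": {"supported": web_search},
        "code_execution": {"supported": code_execution},
    }
    return {"id": model_id, "capabilities": {"server_tools": server_tools}}


models = [sample("model-a", True, True), sample("model-b", False, True)]
# model-b has server_tools.supported == True but does not accept web search.
print(models_with_tool(models, "web_search"))      # ['model-a']
print(models_with_tool(models, "code_execution"))  # ['model-a', 'model-b']
```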

The top-level [`code_execution`](https://platform.claude.com/docs/en/api/models#model_capabilities.code_execution) capability is a different check. It reports whether code that Claude runs in the code execution tool can call the request’s other tools, as in [programmatic tool calling](https://platform.claude.com/docs/en/agents-and-tools/tool-use/programmatic-tool-calling). For Claude Haiku 4.5, for example, the Models API reports `server_tools.code_execution.supported` as `true` and `code_execution.supported` as `false`.
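The two similarly named fields answer different questions, as this sketch shows. The `code_execution_level` helper and its return labels are hypothetical; the Claude Haiku 4.5 values are the ones quoted above.

```python
def code_execution_level(capabilities: dict) -> str:
    """Hypothetical helper: summarize the two code execution flags as one label."""
    # Does the model accept the code execution tool at all?
    accepts_tool = capabilities["server_tools"]["code_execution"]["supported"]
    # Can code running in that tool call the request's other tools?
    calls_other_tools = capabilities["code_execution"]["supported"]
    if not accepts_tool:
        return "none"
    return "programmatic" if calls_other_tools else "tool only"


# Values reported for Claude Haiku 4.5.
haiku_4_5 = {
    "server_tools": {"code_execution": {"supported": True}},
    "code_execution": {"supported": False},
}
print(code_execution_level(haiku_4_5))  # tool only
```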

Each model’s `capabilities` object also includes `async_tools`, which reports whether the model supports [async tools](https://platform.claude.com/docs/en/agents-and-tools/tool-use/async-tools). With async tools, you answer a slow tool call right away and send its result later. When `async_tools.supported` is `false`, a request that includes the `wait_20261101` tool or a `tool_result` block with `status: "running"` returns a 400 error. Even when `supported` is `true`, the API can still reject such a request for another reason, such as a call that [can’t be async](https://platform.claude.com/docs/en/agents-and-tools/tool-use/make-tool-calls-async#which-calls-can-be-async) or an organization with HIPAA readiness enabled.
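A client could detect those two triggers before sending a request. This is a minimal sketch that assumes `wait_20261101` appears in a tool’s `type` field and that `tool_result` blocks sit in each message’s `content` list; the helper names and the sample request are hypothetical.

```python
def uses_async_tools(request: dict) -> bool:
    """Hypothetical helper: does the request contain either async trigger?"""
    # Assumption: the wait tool is identified by its "type" field.
    if any(t.get("type") == "wait_20261101" for t in request.get("tools", [])):
        return True
    for message in request.get("messages", []):
        content = message["content"]
        if isinstance(content, str):
            continue  # plain-text content has no blocks
        for block in content:
            if block.get("type") == "tool_result" and block.get("status") == "running":
                return True
    return False


def rejected_for_async(capabilities: dict, request: dict) -> bool:
    """True when the request is async but the model does not support async tools."""
    return uses_async_tools(request) and not capabilities["async_tools"]["supported"]


# Abbreviated, hypothetical request with a tool call that is still running.
request = {
    "messages": [
        {"role": "user", "content": [{"type": "tool_result", "status": "running"}]}
    ]
}
print(rejected_for_async({"async_tools": {"supported": False}}, request))  # True
print(rejected_for_async({"async_tools": {"supported": True}}, request))   # False
```

A `False` result rules out only the capability mismatch, not the other rejection reasons.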

For the List Models endpoint’s parameters and full response, see the `models/list` method in [the API reference](https://platform.claude.com/docs/en/api/models/list).
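If the list spans more than one page, a cursor loop can collect every model. This sketch assumes the response carries `data`, `has_more`, and `last_id` fields and that the next page is requested with an `after_id` cursor; confirm those names in the reference. The `iter_models` helper and the in-memory pages are hypothetical stand-ins for real HTTP calls.

```python
from typing import Callable, Iterator, Optional


def iter_models(fetch_page: Callable[[Optional[str]], dict]) -> Iterator[dict]:
    """Hypothetical helper: yield every model using cursor pagination."""
    after_id = None  # no cursor for the first page
    while True:
        page = fetch_page(after_id)
        yield from page["data"]
        if not page["has_more"]:  # assumed field name
            return
        after_id = page["last_id"]  # assumed field name


# Hypothetical pages keyed by the cursor that requests them.
PAGES = {
    None: {"data": [{"id": "model-a"}, {"id": "model-b"}],
           "has_more": True, "last_id": "model-b"},
    "model-b": {"data": [{"id": "model-c"}],
                "has_more": False, "last_id": "model-c"},
}

ids = [model["id"] for model in iter_models(lambda cursor: PAGES[cursor])]
print(ids)  # ['model-a', 'model-b', 'model-c']
```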

## Prompt and output performance

Current Claude models excel at reasoning, coding, multilingual tasks, long-context handling, honesty, and image processing. For general and model-specific prompting guidance, see [Prompting best practices](https://platform.claude.com/docs/en/build-with-claude/prompt-engineering/claude-prompting-best-practices).

Claude’s responses suit applications that need detailed, conversational interactions. If you prefer shorter responses, use [prompt engineering](https://platform.claude.com/docs/en/build-with-claude/prompt-engineering) to guide the model toward the length you want.

## Get started with Claude

Use the following resources to integrate Claude into your applications or to try it yourself.

<CardGroup cols={3}>
  <Card title="Start building with Claude" icon="check" href="https://platform.claude.com/docs/en/home">
    Choose a model, pick how you build, and install an SDK.
  </Card>

  <Card title="Quickstart" icon="lightning" href="https://platform.claude.com/docs/en/get-started">
    Learn how to make your first API call in minutes.
  </Card>

  <Card title="Choosing a model" icon="compass" href="https://platform.claude.com/docs/en/about-claude/models/choosing-a-model">
    Establish criteria and pick the right model for your use case.
  </Card>

  <Card title="Pricing" icon="coins" href="https://platform.claude.com/docs/en/about-claude/pricing">
    Complete pricing, including batch discounts and prompt caching rates.
  </Card>

  <Card title="Model deprecations" icon="clock" href="https://platform.claude.com/docs/en/about-claude/model-deprecations">
    Lifecycle status and retirement commitments for every model.
  </Card>

  <Card title="Claude Console" icon="code" href="https://platform.claude.com/">
    Craft and test prompts directly in your browser.
  </Card>
</CardGroup>

Looking to chat with Claude? Visit [claude.ai](https://claude.ai). If you have questions, contact the [support team](https://support.claude.com/) or the [Discord community](https://www.anthropic.com/discord).
